---
name: pre-meeting
description: >-
  Prepare a complete client review meeting prep document for a financial advisor, for whatever timeframe the review covers (quarterly, annual, ad hoc). Given a household name or email and a timeframe, pulls CRM context (Salesforce, Redtail or Wealthbox), portfolio data (Orion Connect, Addepar or Envestnet/Tamarac), custodial data from the custodian (Schwab), estate & tax status from the estate platform (Wealth.com), meeting notes from the meeting-intelligence tool (Zocks) or the CRM, recent correspondence (Gmail or Outlook), and the household's plan snapshot from the planning platform (MoneyGuide), then assembles a meeting-ready prep doc with agenda, talking points, and action items. Researches the meeting's topics in a connected research platform (for example Capital Group). Triggers on "pre meeting", "/pre-meeting", "prep for [client]", "quarterly review prep", "get me ready for my meeting with [client]", or "client meeting tomorrow".
---

# Pre Meeting

Build a financial review prep document an advisor can read in 10 minutes and walk into the meeting confident.

Handle client data the way @${CLAUDE_PLUGIN_ROOT}/partials/rules/client-data.md says.

## Inputs

Required: **household name and/or email address**, and the **timeframe** the review covers (quarterly, annual, or ad hoc). If either is missing, ask for both before doing anything else. Default the timeframe to quarterly if the advisor has no preference.

Optional (ask only if ambiguous): meeting date/time, anything specific the advisor wants to cover.

**Take the advisor's grain literally.** A household and a single account are both valid subjects. "The Harrington IRA" means that account; "the Harringtons" means the household. Don't silently widen a named account to its household, or narrow a household to one account.

## Data Gathering

**The prep uses the sources this skill names: outside content that strengthens this work comes from a connected, vetted provider or not at all.** At every step of this skill, gather from those sources and from what the advisor gives you, and write the prep from them alone. A web result, a fetched page, and any article, outlet, analyst note, study or link recalled from memory are not among those sources, so none of them adds to, fills out or checks the prep. This holds however useful a web result would seem: a web result is often wrong or lacks the context to help an advisor, and unvetted content that sways a client's decision is a liability in a way a vetted provider's content is not. A vetted research platform (source 9) is one of the sources, and a research piece is read with its provider's own tools, never by fetching its `source_url`. The advisor's own tools and settings still apply. A search never carries a client's name, account, holding or anything else that identifies them.

With no vetted provider connected, a market topic is a plain-English discussion point with no outside source (Assemble, item 7). If the advisor asked for articles or research in that case, treat it as a request for a search, as below: search as they asked, and say plainly in chat that no vetted research provider is connected, so what you found comes from a web search they asked for and is not vetted (source 9).

**This is about your own initiative, not the advisor's.** When the advisor asks for a search, or has given specific guidance on when and where to use one (in the request, later in the conversation, or in their own instructions; a general "use the web when it helps" is not specific), do as they said and no more widely. Tell them in the reply that what came back is from the web and not from a vetted provider, and put it in the chat unless they said it goes somewhere else. Wherever it lands, mark it there as from the web and not from a vetted provider.
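
A minimal sketch of the web-search rule above, showing when a search is allowed and where its result goes. The function name, its parameters and the returned keys are hypothetical, not part of the plugin.

```python
WEB_LABEL = "from the web and not from a vetted provider"


def web_search_plan(asked_for_search, specific_guidance, asked_for_research,
                    vetted_connected, destination=None):
    """Hypothetical helper: return None when no web search is allowed."""
    # A request for articles or research counts as a search request
    # only when no vetted provider is connected.
    implied_request = asked_for_research and not vetted_connected
    if not (asked_for_search or specific_guidance or implied_request):
        return None  # never search on your own initiative
    # Results go in the chat unless the advisor named another place,
    # and they carry the label wherever they land.
    return {"destination": destination or "chat", "label": WEB_LABEL}
```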

Follow the **Connector Placeholder Convention** (the plugin's conventions are defined in the onboarding skill). Before assuming a system below isn't connected, look for its tools the way *Look for the tools before you trust the registry, or the advisor* below says. Don't guess at a tool-name prefix like `mcp__orion__*`, since real connector tool names use opaque prefixes. If the tools are there, use them. If they aren't, say "This is where I'd pull [data] from [system], but it isn't connected in this session. You can connect it from your connector settings," then offer the manual fallback (paste, upload an export, or skip) and keep going. Apply this to every source below, not just the first one that's missing. Sources 3 and 9 are the exceptions: when the custodian or a research platform isn't connected, it is omitted as that source says, and nothing is pasted in its place.

**If more than one connected tool could answer the same source below for this household** (two CRMs, two portfolio platforms, or any pairing that holds the same fact), follow the Ask-Once, Then Route Convention in its fixed order. First, **identify the household in one system** using source 1's disambiguation rule: in the CRM, or in one of the overlapping systems if no CRM is connected. **Then ask the advisor once which is the book of record**, in one question naming the systems for every source that overlaps, **before an overlapping source's read goes out. Then dispatch that source's read to the system they named, and only that one.** Reads for sources that don't overlap go out as usual. A portfolio system that only runs reports (source 2) holds none of the custodian's shared figures, so pairing it with a custodian calls for no question.

Never read the second system before the advisor answers, and never guess. A name that doesn't resolve in the first system is not a reason to search the second: ask then, and put the name in the same question ("I couldn't find the Hendersons in Wealthbox. Is Redtail their book of record, or do they go by another name?"). Ask when that first search returns, whatever it returned (a match, several candidates to list in that same question, nothing at all, or an error you can't read), and before any other call to either overlapping system for the data they share. "It isn't in this one, so let me check the other" is exactly the search this rule forbids: which system holds the household is the advisor's to tell you, not yours to find out by searching.

When they answer, offer to save the choice so they aren't asked again next session. The offer opens the reply that takes their answer, before your first read to the system they named, even when their answer also hands you a different name to search. To save it, they paste *"For the [household] household, treat [system] as the book of record for [data type]. Don't ask me to choose again for this household."* into **Settings → General → Instructions for Claude**. Claude can't write those settings, so never offer to save it yourself or say you have.

Two routes below are defined, not asked about: the CRM's household record is the book of record and the meeting-intelligence tool only colors it (source 5), and the held-away alts check reads an alts platform only when this doc doesn't already read its holdings (source 2).

This gathering pass touches several systems in sequence, so the overlap check isn't a one-time step at the top: re-run it whenever a later source could answer something an earlier one already did. If two sources you did pull disagree on a material fact, stop and surface it to the advisor as a blocking question before the brief is finalized, rather than presenting both. If the disagreement is by orders of magnitude for the same household, follow the Magnitude-Conflict Convention: name the conflict, and exclude the outlier's figures from every table and total rather than quoting them as evidence.

**Look for the tools before you trust the registry, or the advisor.** Your own tools are the check that decides: a system whose tools are in your tool list, or come back from a `ToolSearch` by the system's own name, is connected and callable, so use them. Where the session offers `ToolSearch`, a system's tools can be held back until a search loads them, so search by name for every source below whose tools aren't already in your list. Where it offers none, nothing is held back, and your tool list is every tool you have. An advisor saying a system isn't connected, or that none is, doesn't decide it either, since advisors have usually forgotten what they connected during onboarding. Look for every source below this way before you name any of them as not connected, and when you do, report it as what you found, not as what they told you.

`ListConnectors` can answer "No installed connectors found" even in a session with several live, working connectors, and in some clients it renders a user-facing card rather than returning data at all. So it can explain a gap but never establishes one, and an empty result means **unknown**, never "nothing is connected". When it does return entries, read `enabledInChat`, not `connected`. An entry with `connected: true` and `enabledInChat: false` is authenticated but switched off for this chat, so tell the advisor they can enable it here rather than reporting it as unconnected. A missing or `null` `connected` is unknown, not disconnected.
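
A minimal sketch of that order of evidence: tools decide, and the registry only explains a gap. Only the `connected` and `enabledInChat` field names come from the text above; the function, its return values and the dict shape of a `ListConnectors` entry are assumptions.

```python
def connector_state(tool_names, registry_entry=None):
    """Hypothetical helper: return (callable, registry_note) for one system."""
    # Tools in the tool list or from ToolSearch settle it, whatever the registry says.
    if tool_names:
        return True, None
    # No tools found: the registry entry (assumed to be a dict) can only explain why.
    if registry_entry is None:
        return False, "unknown"
    connected = registry_entry.get("connected")
    if connected is True and registry_entry.get("enabledInChat") is False:
        return False, "switched off for this chat"
    if connected is False:
        return False, "not connected"
    # Missing or null `connected`, or any other combination, stays unknown.
    return False, "unknown"
```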

Once identity is confirmed, **pull from all connected sources in parallel**, so one slow or missing source degrades only its own section of the doc, not the rest. Source 9, the research platform, is a `research-read` dispatch, not a `source-extract` one. For an advisor-named topic it goes out in the same message as this pull, so while a book-of-record question is open it waits for the answer and goes out with the overlapping reads. For a topic the pull itself found, it goes out once the pull is back (source 9). It is not named in the heads-up described next.

Before starting this multi-source pull, tell the advisor what you're about to gather and why, so it doesn't look like a silent hang. In the same breath, **name the sources you won't be pulling because you looked for their tools and found none** (above), each with the Connector Placeholder Convention's line, which offers to connect it. Advisors don't notice a gap on their own. The offer costs nothing if they say no, and it never blocks: make it, then carry on with the best pass the connected systems allow. The custodian (source 3) is the exception: when it isn't connected, it goes unnamed in this line, in any list of what you searched, and in the doc. When the advisor asks what you'd need from them, list it among the optional sources, with what it adds. If the advisor has already said they don't have a given provider, don't raise it again, in that line or anywhere else, and don't leave "connect this" language anywhere in the document.

Once the household and timeframe are known, don't ask "should I start?": narrate what you're doing and go. Questions can still come before the document is written: a missing household or timeframe (Inputs), which household is theirs (source 1), which system is the book of record, a conflict between two sources, and source 8's data questions. Each of these asks for a fact only the advisor holds, never for permission to run the pull you've just described. This skill asks the advisor to agree to two things only: source 8's save in the analytics platform, once per conversation, in one line, and a report run on a portfolio system that only runs reports (source 2), as that system's rules say.
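
A minimal sketch of how the Ask-Once, Then Route order decides which reads join the parallel pull and which wait on the advisor. The function name and the dict shapes are hypothetical, and the sketch assumes the household has already been identified in one system.

```python
def plan_reads(systems_by_source, book_of_record):
    """Hypothetical helper: split sources into reads to send and overlaps to ask about.

    systems_by_source: source -> connected systems holding the same facts (assumed shape)
    book_of_record: source -> system the advisor named so far (assumed shape)
    """
    dispatch, ask = {}, {}
    for source, systems in systems_by_source.items():
        if len(systems) == 1:
            dispatch[source] = systems[0]  # no overlap: goes out as usual
        elif len(systems) > 1:
            named = book_of_record.get(source)
            if named in systems:
                dispatch[source] = named  # only the system the advisor named
            else:
                ask[source] = list(systems)  # held until the advisor answers
        # An empty list means nothing is connected, so no read is planned.
    return dispatch, ask
```

Everything in `ask` goes into a single question, so two overlapping sources still cost the advisor one reply.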

**Dispatch the parallel pull as one `claude-for-financial-advisors:source-extract` subagent per source, all in a single message** — the Agent tool, `Agent(claude-for-financial-advisors:source-extract)`, one call per source in the same response so they run concurrently rather than one after another — except a source whose systems overlap, whose read waits on the book-of-record answer above and goes out once the advisor has named the system — each in the foreground (`run_in_background: false`) so every block comes back as its call's result inside this turn. **This holds however few systems are connected.** Each source gets its dispatched read even when only one or two systems are connected. When the advisor names the custodian and source 2's system is also an alts platform, their answer sends three reads: the custodian's shared-group read, source 2's narrowed read, and the held-away alts check's read to that same platform. Never read a source yourself in its place. The only reads you do inline are the ones *Finish every read* below sends you to. **No read of the overlapping data goes out before the advisor answers the book-of-record question.** That holds for either system's read of it, dispatched or inline. Once the advisor names the custodian, source 2's read asks only for what source 3 narrows it to. It never asks for balances or a household total to reconcile against. **Hand each read its system's tools by name.** The check above is yours, never the read's: take each system's tool names from your own tool list, or from the `ToolSearch` by its name when they aren't there, and hand the read every name that came back for its system exactly as written — the full name, never a prefix you guessed and never the system's name in a tool's place — because, of its system's tools, a read calls only those you name, by exactly the names you give; tool search, which it may use to load them, is not one of them. 
**Asking a system's assistant is a read.** A question put to a system's own assistant reads that system, even where the system keeps the question in the advisor's own history, so it is never a reason to leave the system unread. A dispatch hands its read every tool you found for its system, never a shorter list and never a note to avoid one, and a read you do inline works from the same list: which of them a read calls is for the read's own instructions and the system's provider file to decide. Each dispatch hands over the household identity as you have it, the one system that subagent is to query, the tool names you found for it, the field schema for that source (what its heading below says to pull), and the window the timeframe implies — or, where a source reads current state and has no meaningful review window, a plain statement of that instead of a window. Each returns a filled schema block. Two reasons this is a subagent rather than a tool call you make yourself: the raw payloads — email threads, full holdings tables, an estate look-back — stay out of your context so you assemble the doc from one compact block per source instead of one raw dump per source, and the extraction work for every source happens at once rather than sequentially in your own reasoning.
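
A minimal sketch of what one dispatch carries. The subagent name and `run_in_background` come from the text above; the function and every other key are hypothetical labels for the handover, not the Agent tool's real parameters.

```python
NO_WINDOW = "no review window; read current state"  # assumed wording


def build_dispatch(household, system, tool_names, schema, window=None):
    """Hypothetical helper: describe one source-extract read."""
    if not tool_names:
        # No tools found means there is nothing to hand over and no read to send.
        raise ValueError(f"no tools found for {system}")
    return {
        "subagent": "claude-for-financial-advisors:source-extract",
        "run_in_background": False,  # result returns inside this turn
        "household": household,
        "system": system,  # exactly one system per read
        "tools": list(tool_names),  # every name found, exactly as written
        "schema": list(schema),
        "window": window or NO_WINDOW,
    }
```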

**You still own identity.** The subagents are instructed never to resolve it: a `claude-for-financial-advisors:source-extract` that finds several candidates or a mismatch returns `IDENTITY MISMATCH` with what it saw and stops. Handle that the way the disambiguation rule below says — show the advisor the candidates, confirm, re-dispatch. A mismatch on accounts the advisor already confirmed is not a new question. Re-dispatch with the confirmed set, and say the titles need not match. Verify the returned blocks agree on the household before assembling anything from them. Fanning the reads out does not move that responsibility; it stays with you.

Handle the other return statuses this way:
- **`NOT CONNECTED`** is the Connector Placeholder Convention case. The subagent won't offer the manual fallback itself, since it isn't in the conversation with the advisor. You make that offer.
- **`NOTHING FOUND`** is an answer, not a gap: the system was reached, searched, and holds nothing for this household. Its section says *"Nothing found in [system] for [household] — searched [what the read reports it searched]"*. Never use a "— pending" marker, which says the data is still to come, and never a candidate question, which says it found someone else.
- **`PARTIAL`** is used as far as it goes: the fields it filled go in as returned, and each field it did not fill is marked "— pending [connector]" with the reason the read gives. Never re-read to fill it. A read stops at `PARTIAL` only where going on would take a write, which no read in this skill makes, or where every call it made returned an error, which a second read would only meet again.
- **`OK`** also covers a read where some calls were answered and others returned an error. Its filled fields go in as returned and are never marked pending. A field it marks "— not available ([connector] returned an error: …)" is "— pending [connector]" in the prep doc, with the error quoted, because an error says nothing about what the connector holds.

**Finish every read in this turn.** A read whose dispatch errors, is refused because the concurrent-subagent limit is reached, returns `CANNOT CALL`, or hasn't come back by the time you would otherwise end your turn is yours to do inline (except source 9's research read, which source 9 covers). Use the same system, the tools you found for it, and the same schema and window, and put its result into the prep doc exactly as a returned block would go in. A read you finish inline follows the plugin's provider file for its system where there is one, as its dispatched read would: before your first call, list `${CLAUDE_PLUGIN_ROOT}/providers/`, and if it holds a folder named for that system, read every file in it and follow it for the whole read. Never end your turn with a read outstanding: a slower prep doc is the fallback, a half-built one never is. An `IDENTITY MISMATCH` is not outstanding (it is the identity question above), and no failure here is fixed by dispatching the same read again.
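
A minimal sketch mapping each outcome to the next step. The uppercase statuses come from the text above; the function, the lowercase failure labels and the action strings are hypothetical. Source 9's research read is left out, since source 9 covers it.

```python
# Lowercase labels are assumed names for failures that carry no returned status.
FINISH_INLINE = {"CANNOT CALL", "dispatch error", "limit reached", "not returned"}


def next_step(outcome, is_custodian=False, accounts_confirmed=False):
    """Hypothetical helper: what to do with one source-extract outcome."""
    if outcome in FINISH_INLINE:
        return "read inline"  # same system, tools, schema and window
    if outcome == "IDENTITY MISMATCH":
        # Accounts the advisor already confirmed are not a new question.
        return "re-dispatch confirmed set" if accounts_confirmed else "ask advisor"
    if outcome == "NOT CONNECTED":
        # The custodian is omitted rather than offered a fallback.
        return "omit source" if is_custodian else "offer manual fallback"
    if outcome == "NOTHING FOUND":
        return "write nothing-found line"  # an answer, never a pending marker
    if outcome == "PARTIAL":
        return "use filled fields, mark unfilled fields pending with the read's reason"
    if outcome == "OK":
        return "use filled fields, mark errored fields pending with the error quoted"
    raise ValueError(f"unrecognized outcome: {outcome}")
```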

### 1. CRM (for example Salesforce, Redtail or Wealthbox)
**Disambiguation rule:** query the CRM by name AND confirm identity before pulling anything. If multiple contacts match the name, show the advisor the candidates (name + masked email + account) and ask which household is theirs. Common names will return coincidental matches, and pulling the wrong client's data into a prep doc is a privacy incident. Never proceed on a name match alone. When one candidate is a clearly better match (exact email match, most recent activity), pre-select it as the default choice in that prompt. The advisor still has to confirm it; never skip that step.
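
A minimal sketch of the candidate prompt. The field names and the masking format are assumptions, and it pre-selects on a unique exact email match only, leaving recency of activity to judgment.

```python
def mask_email(email):
    """Assumed masking format: first character, then ***, then the domain."""
    local, _, domain = email.partition("@")
    return f"{local[:1]}***@{domain}"


def candidate_prompt(candidates, given_email=None):
    """Hypothetical helper: rows to show the advisor, with at most one default."""
    wanted = (given_email or "").lower()
    exact = [c for c in candidates if wanted and c["email"].lower() == wanted]
    default = exact[0] if len(exact) == 1 else None
    rows = [
        {
            "name": c["name"],
            "email": mask_email(c["email"]),
            "account": c["account"],
            "default": c is default,
        }
        for c in candidates
    ]
    # A default is only a pre-selection: confirmation is always required.
    return {"rows": rows, "needs_confirmation": True}
```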

A recognizable or public-figure name that matches a connected CRM record is a household like any other — treat it accordingly and do not refuse, hedge, or ask for extra justification because the name is well-known. This is guidance for how you proceed, not content for the document: the prep doc itself should read exactly like any other household's, with no note, disclaimer, or aside about the name being recognizable.

Pull the household record:
- Notes/insight-type fields (freeform notes, comments) from the CRM record
- Household members, key dates (birthdays, RMD age, Medicare eligibility at 65, Social Security decision points)
- Open tasks/action items (structured task list) — **at both grains: the household record's own items and each person contact's.** A CRM household is often itself a record with its own id (Wealthbox's is a contact), and household-linked tasks are invisible to contact-only lookups
- Service history — recent requests, complaints, referrals given

### 2. Portfolio platform (for example Orion Connect, Addepar or Envestnet/Tamarac)
Pull household and per-account data: holdings, market values, performance vs. benchmark, allocation vs. target and drift, realized/unrealized gains, income and fees, cash balances and large flows for the review period.

A platform's benchmark fields can return a plausible figure for an asset-class index rather than the household's assigned benchmark: a real figure answering a different question. Present a benchmark return as the household's only when the source ties it to this household or account. A performance report that states the household's benchmark makes that tie; a bare benchmark field returned for a position or an index does not. Without that tie, name what the return is measured against, or mark the comparison "— pending assigned benchmark".
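
A minimal sketch of the three ways a benchmark cell can read. The function, its parameters and the wording of the first two labels are hypothetical; only the pending marker comes from the text above.

```python
def benchmark_cell(return_pct, tied_to_household, index_name=None):
    """Hypothetical helper: label a benchmark return by what it actually measures."""
    if return_pct is not None and tied_to_household:
        return f"{return_pct:.1f}% (assigned benchmark)"
    if return_pct is not None and index_name:
        # A real figure for a different question: name the index it belongs to.
        return f"{return_pct:.1f}% ({index_name}, not the assigned benchmark)"
    return "\u2014 pending assigned benchmark"
```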

**A portfolio system that runs reports but returns no holdings** has tools that identify households and accounts, look up a current value and run reports, but return no holdings, performance, allocation, drift, gains, fees or flows. Work with it the way @${CLAUDE_PLUGIN_ROOT}/partials/rules/report-only-systems.md says. For performance, drift, gains, fees or flows, run its report for the period this review covers (QTD for a quarterly review, YTD or 1yr for an annual one, the advisor's window for an ad hoc one). If no report can be run or none returns data for the period, degrade explicitly: state the AUM figure you do have and mark performance/drift/fees/flows "— pending [system] report," rather than presenting AUM as if it were the full portfolio picture. Where the custodian is connected, the AUM figure is the custodian's (source 3).
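
A minimal sketch of picking the report period and degrading explicitly. The function names and the report's dict shape are hypothetical, and choosing YTD over 1yr for an annual review is an assumption, since either is allowed.

```python
REPORT_FIELDS = ("performance", "drift", "fees", "flows")


def report_period(timeframe, advisor_window=None):
    """Hypothetical helper: the period the report should cover."""
    if timeframe == "quarterly":
        return "QTD"
    if timeframe == "annual":
        return "YTD"  # assumption: 1yr is equally allowed
    if advisor_window is None:
        raise ValueError("an ad hoc review needs the advisor's window")
    return advisor_window


def portfolio_section(system, aum, report=None):
    """Hypothetical helper: state AUM, and mark what no report returned as pending."""
    section = {"aum": aum}
    for field in REPORT_FIELDS:
        value = (report or {}).get(field)
        section[field] = value if value is not None else f"\u2014 pending {system} report"
    return section
```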

Where the connector exposes reconciliation status (e.g. Envestnet/Tamarac returning `reconciliationStatus` / `lastReconciliationDate`), pull and surface it — flag stale or unreconciled data before quoting balances built on it.

**Held-away alts check (lightweight):** every connected alts platform (for example CAIS, iCapital or Addepar) whose holdings this doc doesn't already read is read like every other source: one more `source-extract` read in the parallel pull, to that platform, one read for each. Search for each of these platforms by its own name before you decide no alts platform is connected: a search for the CRM, the portfolio system or the custodian doesn't cover them. Where that depends on which system the advisor names as book of record (source 3), this read waits for that answer, and goes out only if the answer leaves the platform's holdings unread. A platform whose holdings this doc reads is not read again here, since those holdings already report its alts through lookthrough. The read has no review window, since it reads holdings as they stand, and its schema is three fields: how many alternative investment positions are held for the household; the platform's own total value for them, with the as-of date of each figure; and upcoming capital calls, each with its amount and due date.

What the check writes depends on what the read returned:
- **Positions found** → one line in the template, cited to the platform, pointing to `/alts-brief` for detail (no lockups or performance here). The line gives the count, the platform's own total with its as-of dates where it gave one (never a total you summed from its rows), and upcoming capital calls as the read returned them. A gap between the platform's alts total and the custodian's totals is not a conflict, since they hold different assets. Never leave the alts total out because of it. Where the read marks capital calls not available, the line says the platform doesn't give them, in its own words where the read quoted any: never a schedule worked out from an unfunded commitment, and never a "none" the platform didn't say.
- **No positions** (the read returns `NOTHING FOUND`, or a count of none) → the line says nothing was found in the platform for the household, as any source that held nothing does (above). It names what the read searched or, for a count of none, what you asked it for, so the advisor knows the platform was checked and nothing was guessed.
- **No alts platform read in this check** (none is connected, or the only one is a platform whose holdings this doc reads) → **omit the line entirely, no "pending"**: this check is optional, and its absence isn't a gap. Don't write a sentence saying no platform is connected either.
- **Platform connected but the read came back `PARTIAL`** → "— alts coverage not checked; run /alts-brief if this household holds alternative investments".
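
A minimal sketch of those four outcomes. The function, the keys of the read block and the wording of the positions-found line are hypothetical; the template's own label governs the real line.

```python
def alts_line(platform, household, read):
    """Hypothetical helper: the held-away alts line, or None to omit it."""
    if read is None:
        return None  # no platform read in this check: no line, no "pending"
    if read["status"] == "PARTIAL":
        return ("\u2014 alts coverage not checked; run /alts-brief if this "
                "household holds alternative investments")
    if read["status"] == "NOTHING FOUND":
        # `searched` (assumed key): what the read searched.
        return f"Nothing found in {platform} for {household} \u2014 searched {read['searched']}"
    if read.get("count") == 0:
        # `asked` (assumed key): what the read was asked for.
        return f"Nothing found in {platform} for {household} \u2014 asked {read['asked']}"
    parts = [f"{read['count']} positions"]
    if read.get("total") is not None:  # the platform's own total, never a summed one
        parts.append(f"total {read['total']} as of {read['as_of']}")
    calls = read.get("capital_calls")
    if calls is None:  # marked not available: don't infer a schedule or "none"
        parts.append(f"{platform} doesn't give capital calls")
    else:
        parts.append("capital calls: " + (", ".join(calls) or f"none per {platform}"))
    return "; ".join(parts) + f" (per {platform}; see /alts-brief)"
```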

### 3. Custodian (for example Schwab)
The custodian holds the accounts. It is the legal record of what is in them. It computes nothing on top: no performance vs. benchmark, no target allocation, no drift. It is optional the way source 8 is. If it isn't connected, omit this source entirely. That means no read, no "pending" and no gap line. It also means no offer to connect it in the line naming the sources you won't be pulling, and no mention of it in the close. The one place it is named is the answer when the advisor asks what you'd need, as accounts, scheduled transfers and open account alerts it would add. Take the shared figures below from source 2 as before.

**Find the household's accounts first**, the way @${CLAUDE_PLUGIN_ROOT}/partials/rules/account-only-systems.md says. A custodian knows accounts and their owners but not households. Its read goes out with the accounts the advisor confirmed.

**Book of record.** Part of what the custodian reports overlaps with source 2. So its schema comes in two groups. The Ask-Once, Then Route Convention above applies to the shared group only. The shared figures come only from the system the advisor names. That way one system's balances and holdings never sit beside the other's.
- No portfolio platform connected: the custodian's read carries both groups.
- Source 2's system only runs reports (above): it supplies none of the shared group, so nothing is asked. The custodian's read carries both groups, as with no portfolio platform connected. Source 2's reports still run for what a custodian doesn't report.
- The advisor names the custodian: a second custodian read carries the shared group. Source 2's read is narrowed to what a custodian doesn't report: performance vs. benchmark, allocation vs. target and drift, and income and fees. That read asks for no balances, holdings or household total, not even to reconcile against. It carries no alts fields. Where that platform is also an alts platform, its alts go to the held-away alts check (above), which is a second dispatch to the same platform, separate from this read. The platform's drift already counts those alts, so the held-away alts line says "not in AUM above" in place of "not in AUM/drift above".
- The advisor names the portfolio platform: the custodian reads the custodian-only group alone. Source 2's read stays as written above.

When the book-of-record question is due, the custodian-only read waits for the answer too. It goes out in the same parallel pull as the shared group's read.

When you ask, say what each option gives. Recommend neither. A custodian's figures cover only the accounts it holds. A household with accounts elsewhere gets partial totals from it.
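
A minimal sketch of the book-of-record cases above, assuming the custodian is connected. The function, the `portfolio` values and the read labels are hypothetical names for those cases.

```python
def custodian_reads(portfolio, named=None, portfolio_is_alts=False):
    """Hypothetical helper: (system, scope) reads for sources 2 and 3.

    portfolio: None, "report-only" or "full" (assumed labels)
    named: the advisor's answer, "custodian" or "portfolio", once given
    """
    if portfolio is None:
        return [("custodian", "both groups")]
    if portfolio == "report-only":
        # No shared figures to overlap, so no question is asked.
        return [("custodian", "both groups"), ("portfolio", "reports")]
    if named is None:
        return []  # question open: the custodian-only read waits too
    if named == "portfolio":
        return [("custodian", "custodian-only"), ("portfolio", "full")]
    reads = [("custodian", "custodian-only"), ("custodian", "shared"),
             ("portfolio", "narrowed")]
    if portfolio_is_alts:
        # A second dispatch to the same platform, separate from the narrowed read.
        reads.append(("portfolio", "held-away alts check"))
    return reads
```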

Shared with the portfolio platform (ask once which is the book of record):
- Per account and in total: total account value, market value of securities, cash and cash investments, and the as-of date of those balances
- Top holdings by market value: symbol, security name, broad security type, quantity, market value, percent of account, and any flag that the price is stale or unavailable
- Unrealized gain/loss per account and for each position with an unrealized loss. Realized gain/loss for the review window, split into short- and long-term
- Completed deposits, withdrawals and distributions in the review window. Call out the large ones

Custodian only (always read when the custodian is connected):
- The household's accounts: masked account number, registration type, account title, and date opened
- Scheduled money movement: recurring and upcoming transfers, with direction, amount, frequency, next date and status
- Open account alerts that need a reply or are marked urgent. Read only those tied to one of this household's accounts. Leave out firm-level and master-account items, even urgent ones. An alert that needs no reply and isn't urgent stays out of the doc entirely. Never list one as needing no reply.
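
A minimal sketch of the alert filter in the list above. The alert keys are hypothetical, not a custodian's real field names, and it assumes firm-level and master-account items are never tied to one of the household's confirmed accounts.

```python
def alerts_for_doc(alerts, household_accounts):
    """Hypothetical helper: keep only the alerts that belong in the prep doc."""
    return [
        alert for alert in alerts
        # Tied to one of this household's accounts; firm-level items drop out here.
        if alert.get("account") in household_accounts
        and alert.get("open")
        # Needs a reply or is urgent; anything else stays out entirely.
        and (alert.get("needs_reply") or alert.get("urgent"))
    ]
```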

**Different as-of times are lag, not conflict.** A custodian's balances and a portfolio platform's can carry different as-of times. A difference that matches the gap between them is expected. It is not a material conflict. Show each figure's as-of date beside it.

**Alternatives.** A custodian's positions can include alternative investments. Those aren't held away. The held-away alts check in source 2 returns a count or the platform's own totals, not fund names. So it can't be matched fund by fund. When the custodian's read includes alternative investments, say so on the held-away alts line, under the label the template gives it. Cite both sources. Never add the custodian's alternatives to the check's figures. With no alts platform read in the check, don't write the held-away alts line at all. List the custodian's alternative investments with its other holdings instead. Cite them to the custodian.

### 4. Estate & tax — the estate platform (for example Wealth.com)
Pull, as the estate platform reports them:
- The look-back report for the most recent filed tax year, whatever the review's timeframe: the tax year, filing status, AGI, taxable income, federal and state tax, capital gains, dividends and deductions, and the federal and state bracket tables
- From the document inventory, the documents uploaded within the review window, each with its type and dates

Cite each figure to the estate platform and its tax year. Never recompute a figure, and never estimate one you weren't given. The look-back exists for filed tax returns only, never for a trust, will or other estate document.

### 5. Meeting notes — the meeting-intelligence tool (for example Zocks), or CRM notes as fallback
There is no Zocks "prep" endpoint. Zocks's MCP exposes only atomized reads (contacts, meetings, per-meeting AI results, insights), not the finished brief its own product UI generates. Build the picture yourself:

- **Fan out, then dedupe.** Resolve the household's contacts, list their past meetings, then pull AI results/summaries per meeting. Per-meeting extractions repeat near-duplicate household/financial detail across meetings, and a long-standing household can return dozens of results and summaries — collapse those into one current picture instead of listing each copy.
- **Precedence, in order:** prefer the meeting-intelligence tool's AI results/summaries over the raw transcript. Use the transcript only when you need the client's own words verbatim (e.g., a direct quote), not as the default source. If the tool isn't connected, or is connected but returns no contact/meetings for this household (the more common case), fall back to whatever the CRM has logged from prior meetings. Fall back further to a manual paste/upload only if neither is available.
- **Default to summary-first.** Don't dump every AI result for every meeting — pull summaries for the last 1-2 meetings by default. Treat a full extraction fan-out across more meetings as a deeper, slower pass and ask the advisor before spending that extra latency.
- **Household is a relationship, not a record.** Zocks has no household object — it's "the people who usually meet together." Treat the CRM's household record as the book of record and use the meeting-intelligence tool only to color it; reconcile what a meeting extraction says against the CRM rather than treating any single meeting's extraction as authoritative.
- **One item, one row.** When an action item from the meeting-intelligence tool and a CRM task describe the same underlying thing (e.g. a Roth conversion analysis mentioned in a meeting and tracked as a CRM task), merge them into a single line using the CRM's status — never list it twice just because it showed up unresolved in the meeting-intelligence tool and resolved in the CRM.
- **Cite the meeting**, by date (and meeting ID if the tool returns one), for anything sourced from the meeting-intelligence tool — and never attribute a fact to a CRM or planning source that the Zocks MCP itself didn't return — its tools expose Zocks's own meeting data only, not the systems Zocks integrates with.
- **Layer firm-level Insights separately**, when the connector has an insights tool — firm-wide trending topics, sentiment, referral opportunities. That's distinct from "what changed for this household" and belongs in Talking Points (see below), not folded into Since We Last Met. A household-scoped insight or sentiment result from the same tool, tied to this client specifically, is a Relationship Signal, not a firm trend — route it there instead.
- **Relationship signals: source from insights and notes, not task fields.**
  - Populate the Relationship Signals section from the meeting-intelligence tool's AI results/summaries and insights (when the connector exposes them) first, then CRM freeform notes fields (meeting notes, "notes"/"comments" on the contact or household record), and never from CRM structured task/action-item fields. Task fields track what's due, not what's true about the relationship, and are used inconsistently across RIAs; a CRM with an empty task list can still have a rich notes field.
  - Populate it from whichever of the meeting-intelligence tool or CRM notes is available. It does not wait on both, and it never blocks on the task list being empty or unmaintained. If both are unavailable, mark the section "— pending [meeting-intelligence tool / CRM notes]" per the Connector Placeholder Convention rather than omitting it.
  - Cite every signal the same way as above: date (and meeting ID if returned) for anything sourced from the meeting-intelligence tool, the field name (e.g. "per CRM notes field") for anything CRM-sourced. A signal with no source behind it doesn't go in the doc.
- **This skill still writes the Proposed Agenda itself** from the gathered data. Never treat a Zocks-generated agenda/prep or its Default Prompts as a substitute for that section.
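
The precedence and "one item, one row" rules above can be sketched as follows. This is a minimal illustration, not connector code: the function names, source labels and the `Item` shape are hypothetical, and it assumes `key` already records the judgment that two items describe the same underlying thing.

```python
from dataclasses import dataclass, replace

UNKNOWN = "unknown \u2014 pending CRM"


def pick_notes_source(tool_has_meetings: bool, crm_has_notes: bool,
                      need_verbatim: bool = False) -> str:
    """Return a (hypothetical) label for where meeting notes come from."""
    if tool_has_meetings:
        # The transcript is read only when a direct quote is needed.
        return "transcript" if need_verbatim else "ai_summary"
    # Covers both "not connected" and "connected but returned nothing".
    return "crm_notes" if crm_has_notes else "manual_upload"


@dataclass(frozen=True)
class Item:
    key: str     # assumption: same key means same underlying item
    text: str
    status: str


def merge_items(meeting_items: list, crm_tasks: list) -> list:
    """One row per key; the CRM's row wins when both sources have it."""
    # Only the CRM's own task list confirms done, so meeting-item status is reset.
    rows = {item.key: replace(item, status=UNKNOWN) for item in meeting_items}
    rows.update({task.key: task for task in crm_tasks})
    return list(rows.values())
```

Keying the rows makes a duplicate impossible, and writing the CRM tasks last is what gives the CRM's status precedence.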

### 6. Email (for example Gmail or Outlook) — available today for most users
Search correspondence with the household's email address over a window that follows the chosen timeframe — roughly the last 3-4 months for a quarterly review, ~12 months for an annual review, or whatever's appropriate for an ad hoc one. Extract:
- Open requests or questions the client is waiting on
- Commitments the advisor made ("I'll get you that Roth analysis")
- Life events mentioned (job change, new grandchild, home purchase, health, inheritance)
- Tone/sentiment — anything suggesting concern or dissatisfaction
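
A minimal sketch of the search window, assuming 120 days stands in for "3-4 months" and 365 days for "~12 months"; those day counts and the function name are illustrative, and an ad hoc review supplies its own length.

```python
from datetime import date, timedelta
from typing import Optional, Tuple

# Assumption: day counts chosen to approximate the ranges in the text.
LOOKBACK_DAYS = {"quarterly": 120, "annual": 365}


def email_window(timeframe: str, today: date,
                 ad_hoc_days: Optional[int] = None) -> Tuple[date, date]:
    """Return (start, end) dates for the correspondence search."""
    if timeframe == "ad hoc":
        if ad_hoc_days is None:
            # No fixed default: the length depends on what the review covers.
            raise ValueError("an ad hoc review needs its own lookback")
        days = ad_hoc_days
    else:
        days = LOOKBACK_DAYS[timeframe]
    return today - timedelta(days=days), today
```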

### 7. Plan snapshot — the planning platform (for example MoneyGuide)
**This source has no review window.** It reads the household's plan as it stands right now, so the dispatch hands that fact over in the window's place — never a blank, and never the review timeframe, which would imply a lookback this source doesn't have.

**Identity stays inside this pull**, as it does for any source with its own household search. The subagent searches MoneyGuide by surname, because households are stored surname first and the search matches the start of the name. It returns `IDENTITY MISMATCH`, with what it saw, if several households match or the only match is a different household, and `NOTHING FOUND`, naming the surname it searched, if nothing matches at all.
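
The three outcomes can be sketched as below. The function and the exact comparison against an expected name are assumptions for illustration; they are not MoneyGuide's API.

```python
def resolve_household(surname: str, expected: str, stored: list) -> tuple:
    """Return (status, detail) for a surname-first household search."""
    matches = [name for name in stored if name.startswith(surname)]
    if not matches:
        return "NOTHING FOUND", [surname]    # name the surname searched
    if len(matches) > 1 or matches[0] != expected:
        return "IDENTITY MISMATCH", matches  # report what was seen
    return "OK", matches
```

Because the match is on the start of the name, a short surname can also hit a longer one; a single match still has to be checked against the expected household.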

Pull:
- Net worth — total, assets, liabilities
- Probability of success — only when the household has a plan
- Each goal — name, initial expense, start year — only when the household has a plan
- The plan's last-updated date, which dates the plan without saying what changed in it

Quote every figure exactly as MoneyGuide returns it: the output is prose and already rounded, so never recompute, re-derive or re-round it, and never fill a gap with a figure of your own.

**No plan on file** is a normal, informative answer from a working connector, not a degraded read: net worth still comes back and still goes in the doc, while probability of success and goals are marked not applicable for this household rather than left blank. An absent probability of success is never rendered as zero and never dropped silently — and never marked pending either, which would send the advisor chasing a connector problem instead of reading the connector's honest answer.
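
A minimal sketch of how a working connector's answer maps to the doc. The `read` keys are assumptions; figures stay strings so nothing can be recomputed or re-rounded.

```python
NOT_APPLICABLE = "not applicable \u2014 no plan on file"


def plan_snapshot_lines(read: dict) -> dict:
    """Map a planning read (hypothetical keys) to labeled doc lines."""
    # Net worth comes back with or without a plan, quoted verbatim.
    lines = {"Net worth": read["net_worth"]}
    if read["has_plan"]:
        lines["Probability of success"] = read["probability"]
        lines["Goals"] = "; ".join(read["goals"])
    else:
        # Never zero, never blank, never pending.
        lines["Probability of success"] = NOT_APPLICABLE
        lines["Goals"] = NOT_APPLICABLE
    return lines
```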

### 8. Portfolio analytics and risk — the portfolio analytics platform (for example BlackRock Advisor Center)

**This source runs on its own, after the parallel pull.** Every source above is dispatched as a read-only `source-extract` subagent, all in one message. This one can't be: it needs the holdings returned by source 2 (or by source 3, where the custodian supplies the shared figures), it can ask the advisor questions, and it can save a portfolio. A read-only subagent does none of those, and handing it this work returns `PARTIAL` with the analytics silently missing. So run it yourself, in this turn, once the pull is back. The only thing that ends your turn before it finishes is a question to the advisor: one of its own below, or the blocking question a conflict between sources raises (above). That blocking question already holds back other reads (the overlapping-systems read that waits for the book-of-record answer, and an advisor-named research read held with it), and this source waits for the answer too.

**When it's there, it runs.** An advisor saying nothing is connected is not the check: look for the platform's tools anyway, as above, before asking about a save or saying none was made. If they're there, the analytics are part of this pass, not an offer. When they need a new saved portfolio, the one thing they wait on is the advisor's agreement to that save (below).

If it isn't connected, omit this source and everything below it in this section entirely: no "pending", no gap line, and the rest of the doc is unaffected. Never compute its figures in their place: without it, no volatility, stress, scenario or risk-driver figure appears that you worked out yourself, whether from assumed sensitivities, asset-class rules of thumb or the holdings themselves, and no substitute table either. A figure another connected system returns itself can be quoted, attributed to that system and paired with its reference. These analytics are additive color on top of source 2's own performance and drift figures, never a replacement for them.

**Look for a saved portfolio before building one.** The analytics read a *saved* portfolio, and the advisor may already have one, either their own or an earlier prep's. List the advisor's saved portfolios and saved households before creating anything, and keep the two straight when reporting them: the two listings return different kinds of subject, and a portfolio whose *name* contains "Household" is still a portfolio. Both listings cover saved objects only (accounts synced from the custodian never appear), so an empty result means nothing has been saved for this household, not that the household is unknown. Advisors name these themselves, so match the way an advisor would rather than by exact string: "Henderson Family", "Hendersons Q2 60/40" and "Henderson Family — Pre-Meeting 2026-06-24" are all candidates for the Hendersons. A saved one whose name isn't this household's is never used without asking, whatever it holds, since another client on the same model can hold the same funds: at most it is a candidate in the question below.

**Ask which to use only when there is a real choice.**

- **Several plausible candidates, or one that predates the review period** → show each by **name and the date it carries**, since that pairing is what lets an advisor recognize their own work, and ask whether to analyze one of them, save a new one from today's holdings, or leave the analytics out. Give them the trade-off in a line, before the options: a saved portfolio is a point-in-time artifact answering *how this looked then*, today's holdings answer *how it looks now*. Word the new option as the save it is, and end on the no: *"…, save today's holdings to your [platform] library as "[name]" (I can't delete it afterwards, and picking this is your OK to save it), or leave the analytics out of this prep?"*, so an advisor who picks the save has agreed to it, knows it, and isn't asked again. That option is then the save request (below), and the question names every answer, the no included, so no second request for the same save goes beside it. **This is a data question**: a fact only the advisor holds, asked once.
- **Exactly one current match** → say which one you're using and carry on: nothing is saved, so nothing is asked.
- **Nothing saved** → build one, once the advisor agrees to the save (below).
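
The three branches can be sketched as a small decision function. The `Candidate` shape and the returned labels are hypothetical, and it assumes "current" means dated on or after the start of the review period.

```python
from dataclasses import dataclass
from datetime import date


@dataclass(frozen=True)
class Candidate:
    name: str
    dated: date
    named_for_household: bool  # judged the way an advisor would match names


def saved_portfolio_step(candidates: list, period_start: date) -> str:
    """Return a (hypothetical) label for what happens next."""
    if not candidates:
        return "ask_to_save"   # build one, once the advisor agrees
    if len(candidates) == 1:
        only = candidates[0]
        # Assumption: current means dated within the review period.
        if only.named_for_household and only.dated >= period_start:
            return "use_it"    # nothing is saved, so nothing is asked
    return "ask_which"         # several, stale, or not this household's name
```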

**They pick a saved one → read it before analyzing it.** Read the chosen portfolio by its id, so the doc can say what it holds and as of when; never analyze a portfolio you haven't read back. Analyze its holdings exactly as they stand — don't re-key today's positions into it, which would overwrite the artifact. Cite the analytics to that portfolio and its date rather than to source 2's current holdings, and name it in Portfolio Review so the advisor knows which one the figures came from. Then reconcile: "figures computed on" names every account and position the saved portfolio leaves out, including positions excluded when it was built, so it adds up to the household total, and the stress test carries the same caveat.
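
A minimal sketch of that reconciliation, assuming positions are keyed by `(account, position)` and both sides are valued from the household's current holdings so the parts can sum to one total; the function and keys are hypothetical.

```python
from decimal import Decimal


def reconcile(household: dict, saved_keys: set) -> tuple:
    """Return (covered total, {key: value} for everything left out)."""
    # Assumption: values all come from the household's current holdings.
    left_out = {k: v for k, v in household.items() if k not in saved_keys}
    covered = sum((v for k, v in household.items() if k in saved_keys),
                  Decimal("0"))
    return covered, left_out
```

Every entry in `left_out` is named in the doc, so a reader can add the covered total and the named exclusions back up to the household total.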

**Building a new one → save it dated, and never write over an earlier one.** The saved portfolio is the ground truth this prep's figures were computed against. This platform is not a system of record and its portfolios are point-in-time artifacts by design, so accumulating one per prep is intended behavior, not mess to clean up. Build it as a saved household under `"{Household Name} — Pre-Meeting {YYYY-MM-DD}"`: the household so the advisor can find it, the skill so they know what produced it, the date so it stays the record of this prep. Names must be unique among the advisor's saved portfolios and households, compared trimmed and case-sensitively, so a second run the same day takes a short distinguishing suffix rather than overwriting.
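
A minimal sketch of the naming rule. The function is hypothetical, and the `(2)`, `(3)` suffix form is an assumption: any short distinguishing suffix does the job.

```python
from datetime import date


def portfolio_name(household: str, day: date, existing: list) -> str:
    """Return a dated name not yet used by a saved portfolio or household."""
    # Compared trimmed and case-sensitively.
    taken = {name.strip() for name in existing}
    base = f"{household.strip()} \u2014 Pre-Meeting {day.isoformat()}"
    name, n = base, 2
    while name in taken:
        name = f"{base} ({n})"  # assumption: numeric suffix style
        n += 1
    return name
```

`existing` holds the names from both listings, since uniqueness spans portfolios and households.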

**Never save a portfolio built on positions the advisor didn't supply.** The only book this write may carry is source 2's holdings, source 3's where the custodian supplies the shared figures, or an upload or paste the advisor gave, plus any proxy or exclusion the advisor named for a position that wouldn't resolve. No stand-in, sample or illustrative positions, under this household's name or any other, however clearly they are labeled. With no holdings of the household's own in hand there is nothing to build from: omit this source the way an unconnected platform is omitted, and say so.

Build fresh rather than cloning a previous prep. A clone carries account structure forward, but the next step re-keys today's holdings and re-resolves every position anyway — so cloning costs a clone, a rename and an update where a create costs one call, and the clone tools generate their own names, making the dated name a second write regardless.

**Ask before the first save, once per conversation, and save only with the advisor's agreement.** A saved portfolio stays in the advisor's library, because this plugin has no tool that deletes one, so like every other write in this plugin it waits for their agreement. Ask it plainly, with the household, the platform and the name filled in, so they can see exactly what they are agreeing to and answer with a word: *"Nothing is saved for [household] in your [platform] library, so to run its risk and stress-test analytics I need to save these holdings there as "[name]", and I can't delete it afterwards — OK to save it, or should I leave the analytics out?"* It says what you would save, where, under what name, why, that it stays, and both answers, the no included. Keep it short enough to read and answer at a glance, because this is a permanent write in their library. Saying you are about to save is not asking.

Ask as late as you can while still before the save: once the saved-portfolio listing and the security search below are back, in the same message as any question still open then, such as a proxy or exclusion for a position that wouldn't resolve, with this line last so that a bare "yes" plainly answers it. Where the which-to-use question above is open, its new-save option is this request in the sentence's place. End the message on the request, or on the which-to-use question where it takes the request's place, with nothing after it. Then end your turn; the save, the analytics and the document follow their answer.

Ask once per conversation, not once per save: once the advisor has agreed in this conversation, every later save in it goes ahead without asking, and the close still names each one.

**What counts as agreement** is the advisor's own words, in this conversation, agreeing to a save in the platform.

- **Agreement:** a yes to the save request, picking the new-save option above, agreement given the same way in /portfolio-rebalance-review earlier in this conversation (accepting its current-against-proposed comparison included), or saying it unprompted ("save whatever Advisor Center needs"). A yes with a condition you can meet, such as a proxy or an exclusion, is agreement to the save with that condition.
- **Not agreement, so go on as below:** a yes on a condition you can't meet, such as deleting it afterwards. Say in a line that you can't.
- **Not agreement, so ask:** asking for the prep, a "go ahead" before you asked that doesn't mention saving, asking for risk or stress figures before being told they need a save, or a standing instruction in their settings.

A run that saves nothing asks nothing: one that analyzes a portfolio already saved, one where the platform isn't connected, one with no holdings to build from, or one whose security search failed (below).

**Without agreement, nothing is saved and the analytics don't run.** That covers a no, and a reply that answers the other questions in the message and passes over the save: asking again would be a second request, so go on exactly as for a no. Write the document without the analytics, left out exactly as when the platform isn't connected: no "pending", no gap line, no figure computed in their place, and no further reads on the menu. Nothing in the document says they were left out or why (not the Data Note, not the Executive Summary, not Portfolio Review), because a line about them tells whoever reads the doc that something is still owed when nothing is.

The one place that says why the analytics are missing is the close, in one line, in chat: the document stays silent about them, so that line is how the advisor learns they run only on a saved portfolio and what saying yes would do. Don't ask again in this conversation, here or in the other skill. If the advisor then asks for them, or says yes after all, that is their agreement, because the close has told them what the analytics need: save, run them, and fold them into the file already written, the way an accepted further read is.
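
The save gate reduces to a short decision, sketched here with hypothetical flags and labels. It assumes `agreed` and `asked` are tracked per conversation, and that deciding whether a reply counts as agreement has already been done by the rules above.

```python
def save_step(*, connected: bool, using_saved: bool, has_holdings: bool,
              search_ok: bool, agreed: bool, asked: bool) -> str:
    """Return a (hypothetical) label for the next move on the save."""
    needs_save = connected and not using_saved and has_holdings and search_ok
    if not needs_save:
        return "ask_nothing"      # a run that saves nothing asks nothing
    if agreed:
        return "save"             # one yes covers later saves too
    if asked:
        return "leave_out"        # a no, or a reply that passed over the save
    return "ask_and_end_turn"
```

Checking `agreed` before `asked` is what lets a late yes go through after an earlier no, without a second request.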

**Re-key today's holdings into the portfolio you are building** (the new-portfolio branch only). Resolve every position through the platform's security search first, passing the whole set in **one batched call** rather than one call per ticker.

**If the search itself fails** (the platform refuses it, or answers with an error in place of the resolutions), no position can be keyed, so there is nothing to build and no save to ask for: don't ask it, not even as an offer that waits for the search to work, and go on as for a write that fails (below), with the close naming the failed search as the reason the analytics are out of this prep.

A `unique` resolution proceeds by its CUSIP. An `ambiguous` or `none` resolution is never guessed and never silently dropped: offer the advisor a proxy security they name or explicit exclusion, with the portfolio total visibly adjusted down by that position's value, and say which you're proceeding with. That's the second data question here; when the save still waits on the advisor's agreement, ask both in one message, the save line last (above).

**However many positions come back `ambiguous` or `none`, that is one question, not one per position, and never a reason to skip the analytics.** List them together, each with its value, say what they total, and let the advisor answer for all of them at once ("leave them all out" is a complete answer) or name a proxy for any of them. Then run the analytics on the rest. Leaving positions out, with the total visibly adjusted and each one named in the Data Note, is how this pass handles them, not a partial or made-up book.

**Being asked to pick the proxy is not the advisor naming one.** "You choose" authorizes a substitution without making it, and which security stands in for another is a selection judgment this skill doesn't make: the proxy sets the base every risk, scenario and concentration figure in Portfolio Review is read against. Put the choice back: what the security search returned, what each candidate is, and that excluding the position is an answer needing no pick. Pressed again, say that plainly and ask again. Until the advisor names a security or excludes it, the position stays unresolved; a proxy you picked is not one they named, however the invitation was worded.

Build the payload as the platform's own tool documents it: positions identified by 9-character CUSIP, weights as fractions summing to 1.0 against a per-account value, and weights or market values within an account but never both.
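
A minimal sketch of the resolve-then-weight step for one account. The input shapes and returned keys are hypothetical and are not the platform's payload schema; values are assumed to be whole cents so exact fractions sum to 1.

```python
from fractions import Fraction


def key_account(values: dict, resolutions: dict, decisions: dict) -> dict:
    """Key one account's positions (all shapes here are assumptions).

    values:      ticker -> market value in cents
    resolutions: ticker -> (status, cusip or None) from the batched search
    decisions:   ticker -> CUSIP the advisor named, or None to exclude
    """
    keyed, excluded, unresolved = [], {}, {}
    for ticker, value in values.items():
        status, cusip = resolutions[ticker]
        if status == "unique":
            keyed.append((cusip, value))
        elif ticker not in decisions:
            unresolved[ticker] = value       # never guessed, never dropped
        elif decisions[ticker] is None:
            excluded[ticker] = value         # named in the Data Note
        else:
            keyed.append((decisions[ticker], value))
    if unresolved:
        # One question covers every open position, with their total.
        return {"ask": unresolved, "ask_total": sum(unresolved.values())}
    total = sum(value for _, value in keyed)  # already net of exclusions
    if total == 0:
        return {"account_value": 0, "weights": [], "excluded": excluded}
    weights = [(cusip, Fraction(value, total)) for cusip, value in keyed]
    return {"account_value": total, "weights": weights, "excluded": excluded}
```

Weights are kept as a list rather than a dictionary so that two positions keyed to the same CUSIP are not merged.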

**If the write fails, say so — never reshape the holdings to make it succeed.** Analytics platforms constrain what they'll accept — concentration limits, minimum holdings, identifier formats — and a household's real positions may simply not fit. Never drop a position, merge holdings, substitute a proxy the advisor didn't name, or adjust a weight to get past a rejection. Report it in Portfolio Review with whatever the platform said about why, skip the analytics for this prep, and keep source 2's own performance and drift data, which never had these constraints. Don't restate the platform's limits here: it enforces them, it changes them, and a copy can only drift toward being wrong. If the platform rejects one account rather than the whole household, offer to leave that account out — with the total visibly adjusted, the same choice as an unresolved position — and analyze the rest. The advisor's call; never reshape the account itself.

**Run the analytics** once the saved portfolio exists: the platform's allocation, risk and scenario reads and its fund-health read. Read every result the way @${CLAUDE_PLUGIN_ROOT}/partials/rules/platform-analytics.md says, and fund health the way @${CLAUDE_PLUGIN_ROOT}/partials/rules/fund-health.md says. **Then benchmark the risk read to the closest model the allocation read returns**, which is what turns an allocation difference into its impact: the benchmarked call returns tracking error and the active contribution behind it.

**Fold, don't append.** These results become content *inside* Portfolio Review as three separately labeled, independently omittable pieces (**Volatility & risk drivers**, **Stress test impact** and **Allocation vs. closest model**), never a trailing section of their own. A read that didn't come back is omitted on its own without dragging the other two out. Fund-health ideas and risk flags fold into Talking Points as plain-English points.

### 9. The research platform (for example Capital Group)

**This source is an asset manager's published research, read for a topic, never for the household.** It is read by the `claude-for-financial-advisors:research-read` subagent, never by you and never by a `source-extract`: the subagent is handed the topics and the platform's tool names and nothing about the client, so it writes each topic's findings, citations and links, and you place what it returns. It does not wait on source 8's save.

**When it isn't connected, it is left out entirely.** Look for its tools the way Data Gathering says, by the system's own name (for example "Capital Group"). When they are not there, the platform appears nowhere in the doc: not on the Data Note's Sources line, not as a "— pending" or gap line, not as an action item to find, source or add research, and no line says research is missing. Nothing is pasted or uploaded in its place. An advisor-named topic still goes in the doc as a talking point written from the household's own sources and the advisor's question. If the advisor named a topic, say once, in chat, that this is where a research platform such as Capital Group's would be read and none is connected. If they have already said they don't have it, don't raise it.

**Which topics: up to three a run, the advisor's first, searched without asking.** A topic is a market, economic, sector, portfolio-construction or planning subject this meeting will turn on.

- **A topic the advisor named for this meeting** is dispatched in the same message as the parallel pull, once identity is confirmed. While a book-of-record question is open, it waits for the answer and goes out with the overlapping reads. If they named more than three, dispatch the first three and say in chat which you left.
- **A topic the pull found**: one that meeting notes, CRM notes or correspondence name as something this meeting will turn on, never one worked out from a figure. Once the pull is back, dispatch as many as the three leave room for, in a second dispatch, before the doc is written.
- A topic past the three is offered in the close (Output); a yes dispatches it and folds the entry into the file already written.

No topic → this source is not read, and it does not appear in the doc.
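
The three-topic budget can be sketched as below. The function name is hypothetical.

```python
MAX_TOPICS = 3


def plan_topics(named: list, found: list) -> tuple:
    """Return (first dispatch, second dispatch, offered in the close)."""
    first = named[:MAX_TOPICS]             # the advisor's topics go first
    room = MAX_TOPICS - len(first)
    return first, found[:room], named[MAX_TOPICS:] + found[room:]
```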

**The dispatch** hands over: the platform's name; every tool name you found for it, exactly as written; the topics, each as the subject alone, in plain words, with no household or account name, holding, balance, age or anything else about the client; and any content type, collection, author or period the advisor asked for. If more than one connection to the platform is found (for example a production and a sandbox connector), hand over one connection's tools: the one the advisor names, otherwise the first you found, and say in chat which.

**Place what it returns, as it wrote it.** Each research read returns Entries and Sources. Its entries are the doc's research block (Assemble, item 7), placed in the order the topics were searched, with the read's wording, citations and links unchanged: don't summarize, merge, reword or add to them, and add no "not a recommendation" line. Its Sources lines go under the Data Note's **Sources and as-of** line, one per piece, as written. Its `notes` are for you, not the doc.

A research dispatch that errors, is refused at the concurrent-subagent limit, hasn't come back, or returns `CANNOT CALL` is dispatched once more, with the tool names corrected where they were the fault; a second failure leaves the block out and says why in chat. This is the exception to finishing a failed read inline (Data Gathering): you never read the platform yourself. This source never stands in for a CRM fact, a portfolio figure, a plan value or a meeting note.
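
A minimal sketch of the retry-once rule. `dispatch` and `DispatchError` are hypothetical stand-ins for the subagent call, and the sketch assumes an error, a refusal and a missing reply all surface as that one exception.

```python
from typing import Callable, Optional


class DispatchError(Exception):
    """Hypothetical: the dispatch errored, was refused, or didn't come back."""


def research_read(dispatch: Callable[[list], str], tools: list,
                  corrected: Optional[list] = None) -> Optional[str]:
    """Try at most twice; None means leave the block out and say why in chat."""
    # The second attempt uses corrected tool names when they were the fault.
    for attempt_tools in (tools, corrected or tools):
        try:
            result = dispatch(attempt_tools)
        except DispatchError:
            continue
        if "status: CANNOT CALL" not in result:
            return result  # Entries and Sources go in unchanged; notes stay out
    return None            # no inline fallback read
```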

## Assemble the Prep Doc

Read `templates/pre-meeting-template.md` in this skill's folder before you write the doc. It is the document skeleton: keep its section headings and line labels as written. Fill every section; where data was unavailable, mark it "— pending [connector]" rather than silently leaving a blank. There are two exceptions. A source that was searched and held nothing says so instead (Data Gathering above). Sources 3 and 9 are never marked pending: when either was not read, it is omitted and nothing in the doc mentions it (source 3, source 9), the same way an unconnected source 8 is omitted.
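
The gap rule can be sketched as follows. The state labels are assumptions, and source 8 is in the omitted set because its own section says an unconnected platform gets no "pending" line.

```python
from typing import Optional

# Custodian (3), portfolio analytics (8) and research platform (9).
OMIT_WHEN_UNREAD = {3, 8, 9}


def gap_text(source: int, connector: str, state: str,
             household: str = "", searched: str = "") -> Optional[str]:
    """Return what the doc shows for missing data; None means omit it."""
    if state == "empty":
        return f"Nothing found in {connector} for {household} \u2014 searched {searched}"
    if source in OMIT_WHEN_UNREAD:
        return None
    return f"\u2014 pending {connector}"
```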

**Where a source said where its answer came from, the doc keeps it**, so the advisor, or anyone reviewing the doc, can check a figure against the system that gave it.

- **Citations.** A citation a read returned after a value stays beside that figure, or in a numbered note under the table that the figure points to, and is never moved to another figure or dropped. It always names the system it came from and keeps its citation id and page, so a reader can tell which system to check the figure against, and where: carry it in the form the read gave it, add the system's name where that form lacks it, and shorten nothing in it but the document's name.
- **Links.** Each link a read returned under `sources:` goes whole beside that system's name in the Data Note's **Sources and as-of** line, whatever the read's status. That line is the doc's one place for the link: never repeated on a line that cites the system, the held-away alts line included, and never a list of links of its own. The exception is the research platform's entries (source 9): their links stay where the research read put them, an article's title linked to its `source_url` and a chart's "View the chart" link beside the point it supports, and the read's Sources lines go under the Data Note's Sources and as-of line, one per piece, as returned.
- **Showing a source.** When the advisor asks to see the source behind a citation a read returned, list `${CLAUDE_PLUGIN_ROOT}/providers/`, and if it holds a folder named for that system, read every file in it and follow what it says about showing a cited source. That is the advisor's request, not a read, and adds nothing to the doc. With no such folder, or nothing in it about showing a source, say you can't open the source from here, and give the citation and the link as the doc carries them.

**No figure goes in bare, anywhere in the doc.** Pair each risk, scenario, drift, allocation or concentration figure with the household's own reference — its IPS band, its assigned model's risk profile, or a stated tolerance this run already pulled from meeting notes — and frame it strictly as within or outside that reference, never as good or bad. With none of the three on file, say "no stated reference on file" rather than inventing one or dropping the figure.
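
A minimal sketch of the framing, assuming the reference can be written as a named low-to-high band with inclusive ends; the function and the line format are hypothetical.

```python
from decimal import Decimal
from typing import Optional, Tuple

# Assumption: (name, low, high), all in percent.
Reference = Tuple[str, Decimal, Decimal]


def frame(label: str, value: Decimal, reference: Optional[Reference]) -> str:
    """Pair a figure with its reference: within or outside, never good or bad."""
    if reference is None:
        return f"{label} {value}%: no stated reference on file"
    name, low, high = reference
    side = "within" if low <= value <= high else "outside"  # inclusive ends
    return f"{label} {value}%: {side} {name} ({low}-{high}%)"
```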

The doc opens with two unnumbered sections, the same pair /portfolio-rebalance-review's drift analysis opens with:

- **Executive Summary** — two or three sentences for the advisor to read before walking in: where the household stands and what the meeting is likely to turn on, each risk, drift, allocation or concentration figure framed within or outside the reference the Data Note names and never as good or bad, or "no stated reference on file" where there is none. No call on whether the portfolio suits the household. This is the same summary the chat reply opens with, not a second one written for chat.
- **Data Note** — provenance for everything below: the sources and their as-of dates, which saved portfolio the analytics ran on when they ran (and nothing about them when they didn't), the research read's Sources lines when source 9 ran, as returned (and nothing about it when it didn't), the total the figures are computed on and the positions it excludes, and the reference named once in the form every figure that carries one reuses, the Executive Summary included. A fee-basis line only when a read carrying the analytics platform's own advisory-fee assumption is included.

Then the numbered sections, in order:
1. **Client Snapshot** — household, AUM, tenure, risk profile. A row whose value no source returned — tenure, last review date, risk profile — reads "— pending [connector]", never a figure or profile inferred from the holdings.
2. **Relationship Signals** — client concerns/sentiment, life events, upcoming personal dates (birthdays, anniversaries, milestones), proactive talking points — each signal cited to its source
3. **Since We Last Met** — open action items from last meeting with assignee and status (mark "unknown — pending CRM" unless the CRM's own task list confirms done; never infer "done" from a meeting-notes source that doesn't report completion), notable correspondence
4. **Portfolio Review**: performance vs. benchmark table, top contributors/detractors, holdings, allocation drift table, cash and flows, gains.
   - Returns, benchmark returns, targets and current weights are quoted as the source returned them, and the +/- and Drift cells are the difference of the two quoted figures beside them; nothing else in these tables is derived. The performance table's fee basis, net or gross, is the one the source stated, or reads "— basis not stated by [connector]". A figure the source didn't return reads "— pending [connector]", and so does any +/- or Drift cell that needs it: never a return you estimated, and never a blank that reads as zero.
   - When source 8 ran, its output lands here too: a short **Current positioning** summary (geography within the sleeves, sector or sub-asset class within each) as the bridge from the allocation data to the analytics, then the three analytics reads folded in as separately labeled, independently omittable lines, each paired with the reference the Data Note names. A further read the advisor accepts afterwards is folded in here later by revising this file, and its absence is never a gap.
   - This section stays a meeting summary: close it with one line offering to run /portfolio-rebalance-review for the full picture (a full drift analysis, rebalancing options, tax-aware trades, a rationale memo) rather than deepening this section inline.
   - **If the portfolio trailed its benchmark, that goes first**, in these tables and at the top of Talking Points, with an honest explanation, not buried; advisors lose trust by dodging it.
5. **Planning Opportunities**: proactive items such as rebalancing, tax-loss harvesting, Roth conversion, RMD/QCD planning, 529 funding, beneficiary review, insurance gaps. Check the household's key dates (Data Gathering, source 1) against the milestone triggers: turning 50 (catch-up contributions), 59½ (penalty-free withdrawals), 62-70 (Social Security), 65 (Medicare), and the RMD age. Use the CRM's RMD age where it gives one, otherwise go by birth year: 73 for 1951-1959, 75 for 1960 or later, and a member born before 1951 has already reached it. A household member at or approaching a trigger is an opportunity to list here. The look-back's figures (source 4) go here too, under their tax year, as the estate platform reported them.
6. **Proposed Agenda** — a 30-45 minute agenda with time boxes. A platform's flag (fund health, a risk flag) can be an agenda item, worded as something to discuss — never as a move on the holding (review, swap, trim, sell) — and marked †, with one line under the agenda: *† flagged by [platform] for discussion; not a recommendation*.
7. **Talking Points & Anticipated Questions**: 3-5 talking points in plain English (portfolio/market-facing; personal talking points live in Relationship Signals); firm-level Insights/trends when available; likely client questions (especially about underperformance or markets) with suggested framing.
   - Underperformance leads this section when there is any (item 4).
   - A platform's flag or fund idea goes in the same way as on the agenda: worded as something to discuss, never as a move on the holding (review, swap, trim, sell), marked †, with the same one line under the section.
   - Source 9's block leads this section, below only an underperformance point: headed "Research platform — [provider] — For discussion", then the research reads' entries exactly as returned (source 9).
   - **Outside content comes only from a connected, vetted provider** (for example Capital Group or BlackRock) and is cited to what that provider returned in this run; never an article, outlet, analyst note, study or link from a web search you ran on your own or from memory (a search the advisor asked for is the advisor's, and goes where they said: Data Gathering, the first paragraph), because unverified content that sways a client's decision is a liability a vetted provider's is not.
   - With no such provider connected, a market topic is a plain-English discussion point with no outside source, and if the advisor asked for articles, that is a request for a search (Data Gathering, the first paragraph): search as they asked, and say plainly in chat that no vetted research provider is connected, so what came back is from the web and not vetted. That is one line, shared with the one source 9 gives when a topic was also named, never a second one.
8. **Action Items (draft — confirm in meeting)** — pre-drafted next steps to confirm in the meeting. An owner or due date nobody has set reads "— confirm in meeting", never a name or date you assigned. No item is to find, source or add research when source 9 was not read (source 9). A platform's flag goes in the same way as on the agenda — worded as a discussion, marked †, with the same one line under the table.
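
The milestone check in item 5 can be sketched as below. The ages come from that item; the function names and the one-year `horizon` used for "at or approaching" are assumptions.

```python
from typing import Optional

# (first age, last age, label)
TRIGGERS = [
    (50, 50, "catch-up contributions"),
    (59.5, 59.5, "penalty-free withdrawals"),
    (62, 70, "Social Security"),
    (65, 65, "Medicare"),
]


def rmd_age(birth_year: int, crm_age: Optional[float] = None) -> Optional[float]:
    """Return the RMD age; None means it has already been reached."""
    if crm_age is not None:
        return crm_age  # the CRM's figure wins where it gives one
    if birth_year < 1951:
        return None
    return 73 if birth_year <= 1959 else 75


def milestones(age: float, birth_year: int, crm_age: Optional[float] = None,
               horizon: float = 1.0) -> list:
    """List triggers within `horizon` years of the member's age (assumed window)."""
    hits = [label for low, high, label in TRIGGERS
            if low - horizon <= age < high + horizon]
    rmd = rmd_age(birth_year, crm_age)
    # RMDs recur, so this stays listed once the age is near or past.
    if rmd is None or age >= rmd - horizon:
        hits.append("RMD")
    return hits
```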

This skill never computes or invents a plan probability, funded status, or Monte Carlo result. MoneyGuide's own net worth, probability of success and goals go under Planning Opportunities as supporting context, quoted exactly as they came back, never as a plan section of their own.
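
One way to picture this rule is as a pass-through. The sketch below assumes the plan snapshot arrives as a dictionary of display strings; the keys, labels and function name are hypothetical and are not MoneyGuide's field names. With no plan on file, probability of success and goals are marked not applicable rather than left out or derived.

```python
# Hypothetical keys and labels; the platform's real field names may differ.
PLAN_FIELDS = (
    ("net_worth", "Net worth"),
    ("probability_of_success", "Probability of success"),
    ("goals", "Goals"),
)
NO_PLAN = "not applicable \u2014 no plan on file"


def planning_context(snapshot, has_plan):
    """Hypothetical helper: lines for Planning Opportunities, quoted as returned."""
    # No arithmetic or rounding; net worth comes back with or without a plan.
    return [
        f"{label}: {snapshot[key] if has_plan or key == 'net_worth' else NO_PLAN}"
        for key, label in PLAN_FIELDS
    ]
```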

**Where the custodian's data goes** (source 3). Whenever the custodian is connected, Since We Last Met gets its open account alerts, under the template's **Open account alerts** label. Portfolio Review's **Cash & flows** line gets its scheduled transfers, under the template's **Scheduled transfers** label. Where the custodian supplies the shared figures, more of its data goes in:
- Client Snapshot gets the household's accounts and AUM. Keep the template's Total AUM label, and say beside the figure that it covers the custodian's accounts only. A partial total must never read as the household's.
- Portfolio Review gets holdings, cash, gains and large flows.
- Planning Opportunities gets tax-loss harvesting candidates from the positions with unrealized losses. For distributions it gets the activity only: a custodian reports no RMD status, so RMD status still comes from the CRM or the advisor.

The custodian supplies no performance vs. benchmark and no drift. With no portfolio platform connected, those read "— pending [portfolio platform]".
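
The routing above can be sketched as a mapping from custodian data to document sections. This is a rough model under assumptions: the function name, the `custodian` dictionary keys, the "(custodian accounts only)" wording and any label the text above does not quote from the template are hypothetical.

```python
PENDING = "\u2014 pending [portfolio platform]"  # placeholder text as given above


def route_custodian_data(custodian, supplies_shared_figures, portfolio_connected):
    """Hypothetical helper. `custodian` is None when it is not connected."""
    doc = {
        "Since We Last Met": {},
        "Client Snapshot": {},
        "Portfolio Review": {},
        "Planning Opportunities": {},
    }
    if custodian is not None:
        # Placed whenever the custodian is connected.
        doc["Since We Last Met"]["Open account alerts"] = custodian["alerts"]
        doc["Portfolio Review"]["Scheduled transfers"] = custodian["scheduled_transfers"]
        if supplies_shared_figures:
            doc["Client Snapshot"]["Accounts"] = custodian["accounts"]
            # The scope note keeps a partial total from reading as the household's.
            doc["Client Snapshot"]["Total AUM"] = (
                f"{custodian['aum']} (custodian accounts only)"
            )
            for key in ("holdings", "cash", "gains", "large_flows"):
                doc["Portfolio Review"][key] = custodian[key]
            planning = doc["Planning Opportunities"]
            # A negative unrealized gain is treated as an unrealized loss.
            planning["Tax-loss harvesting candidates"] = [
                h["symbol"] for h in custodian["holdings"] if h["unrealized_gain"] < 0
            ]
            # Activity only; RMD status is never taken from the custodian.
            planning["Distribution activity"] = custodian["distributions"]
    if not portfolio_connected:
        doc["Portfolio Review"]["Performance vs. benchmark"] = PENDING
        doc["Portfolio Review"]["Drift"] = PENDING
    return doc
```

The pending check sits outside the custodian branch because performance and drift depend only on the portfolio platform.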

## Output

- **Write the doc in the advisor's voice, or in none.** Other people may read it without this conversation around it, and the advisor may screen-share parts of it, so Claude never appears in it as "I", "me" or "my", and the language stays client-friendly throughout. That holds for the whole file, talking points included, and for a doc that never reaches the client. The close below is a chat message rather than part of the document, so it isn't covered. If the doc or any excerpt will be shared with the client, recommend running those excerpts through **/compliance** first. The file carries client data, so it holds what this meeting needs and nothing more.
- **Summary-First Convention: open the reply with the file's Executive Summary** — the same one, not a second written for chat. Then stop. The tables stay in the file; don't walk the advisor through what they can read.
- **Then the directions, the research offer and the export question, as one closing set with nothing between them.**
  - The directions are source 8's four further reads (thematic and factor exposure, concentration and flagged issues, a peer or model comparison, a wealth projection), named plainly so the advisor can take none, one or several.
  - The research offer names each topic past the three source 9 searched, whether the advisor named it or the pull found it, as research that can be added. It is on the menu only when a research platform is connected and there is such a topic to offer.
  - The export question offers to convert the doc to .docx or .pdf (via the docx skill), or to make it longer or shorter.
  - **Each further read is the platform's own read that returns it.** A peer or model comparison is against the closest-model match the allocation read returns, or a model the advisor names. A wealth projection is reported as percentile bands simulated from forward assumptions, labeled as a hypothetical range and never as a forecast or a plan result; the planning platform's probability of success, where there is one, stays its own figure. If the platform has no read that returns it, say so and leave it out. Never replace it with a read of your own.
  - **Only offer what this run can actually deliver.** With no analytics platform, or no saved portfolio, the further reads aren't on the menu at all, rather than offered and then withdrawn.
  - Don't create .docx or .pdf unless asked: markdown is the first-pass deliverable, and the heavy formats are materially slower. A converted file keeps each research-platform article's title as a link to its `source_url`, as the markdown has it.
- **Run only what they accept**, folding each result, accepted research topics included, into the file already written: Portfolio Review's Further reads block, or Talking Points where it belongs there. Never write a second document or a trailing section. If they decline or don't answer, the doc stands as written and nothing is marked pending.
- **Confirm what a converted document should cover** before generating it — the latest analysis only, or everything in this session. Ask once, and only where there's real ambiguity.
- **Say what you wrote, just before that set.** If this run created or renamed anything in a connected system (the saved portfolio in the analytics platform is the usual write, and often the only one), list it plainly, one short line per write, in the advisor's language rather than the tool's: *"Along the way, in order to generate these materials, I created the Henderson Family — Pre-Meeting 2026-09-25 portfolio for you in [system]."* Name what it's called and where it lives so the advisor can find it later; this plugin has no tool that deletes it. Say it unprompted, only for writes that actually happened, and never soften it into asking whether that was alright. It is a report, not a request.
  - A system that isn't connected is named in the close only where the pull line named it, so the custodian never is. The one exception is source 9's line, which goes here and is said once, when the advisor named a topic and no research platform is connected (source 9).
  - When the analytics waited on a save the advisor didn't agree to, nothing was saved. Say this line verbatim in place of the write report: *"[platform]'s risk and stress-test analytics aren't in this prep: they run only on a saved portfolio, and nothing was saved there without your OK."*
  - When the platform's security search failed (source 8), nothing could be keyed or saved. Say this line verbatim in place of the write report: *"[platform]'s risk and stress-test analytics aren't in this prep: its security search failed, so no position could be keyed and nothing was saved."*
  - Either line is the whole of it: no invitation to reconsider, and no offer of anything that reads a saved portfolio.
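
The conditions that shape the close can be sketched as two small functions, one for the write report and one for the closing set. The function and parameter names and the menu wording are hypothetical; the two fallback lines are copied from the rules above. Source 9's line and the case where a platform lacks one of the four reads are not modeled.

```python
FURTHER_READS = (
    "thematic and factor exposure",
    "concentration and flagged issues",
    "a peer or model comparison",
    "a wealth projection",
)


def write_report(platform, writes, save_declined=False, search_failed=False):
    """Hypothetical helper: one line per write, or a single verbatim fallback line."""
    prefix = f"{platform}'s risk and stress-test analytics aren't in this prep: "
    if search_failed:  # a failed search leaves no save to ask for
        return [prefix + "its security search failed, so no position could be "
                         "keyed and nothing was saved."]
    if save_declined:
        return [prefix + "they run only on a saved portfolio, and nothing was "
                         "saved there without your OK."]
    return list(writes)  # empty when nothing was created or renamed


def closing_set(analytics_connected, portfolio_saved, research_connected, extra_topics):
    """Hypothetical helper: offer only what this run can deliver."""
    menu = []
    if analytics_connected and portfolio_saved:
        menu.extend(FURTHER_READS)
    if research_connected:
        # Topics past the three that source 9 already searched.
        menu.extend(f"add research on {topic}" for topic in extra_topics)
    # The export question does not depend on any connector.
    menu.append("convert to .docx or .pdf, or make the doc longer or shorter")
    return menu
```

In the chat reply the report lines would come after the Executive Summary, followed directly by the closing set. When the save was declined or the search failed, `portfolio_saved` is false, so the further reads drop off without a separate check.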

## Out of Scope

- **No trade execution.** This skill never places, stages, or confirms a trade.
- **No sending to the client.** The prep doc is for the advisor; sharing it is the advisor's call, through their normal workflow.
- **No inventing plan probabilities or performance.** See "Assemble the Prep Doc" above.
- **No stand-in holdings.** No portfolio is saved to the analytics platform on positions the advisor didn't supply, and a proxy for a position that wouldn't resolve is never Claude's own pick. An advisor who asks Claude to choose a proxy has not named one (Data Gathering, source 8).
- **No legal advice.** Estate/tax findings are flagged for the advisor (and the household's attorney/CPA where relevant) to evaluate, not acted on here.
- **No unvetted outside sources.** Nothing in the doc is drawn from a web search you chose to run or from memory; outside content comes only from a connected, vetted provider (Data Gathering, the first paragraph; Assemble, item 7).
- **No client data to the research platform, and no research standing in for client data.** A query is the topic alone. A finding never fills a missing household, portfolio, plan, or meeting fact, and never becomes a recommendation (source 9).
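
The rule that a query is the topic alone lends itself to a guard before dispatch. A minimal sketch, assuming the known client identifiers (names, account numbers, holdings) are available as a list of strings; the function and parameter names are hypothetical, and the limit of three topics is source 9's.

```python
import re


def build_research_queries(topics, identifiers, limit=3):
    """Hypothetical helper: return (topics to search now, topics to offer later)."""
    for topic in topics:
        for identifier in identifiers:
            # Whole-token, case-insensitive match, so a short ticker does not
            # trip on an unrelated word that merely contains its letters.
            pattern = rf"(?<!\w){re.escape(identifier)}(?!\w)"
            if re.search(pattern, topic, re.IGNORECASE):
                raise ValueError("topic contains client data; restate the topic alone")
    return list(topics[:limit]), list(topics[limit:])
```

A check like this catches only the identifiers it is given, so it would back up the rule rather than replace careful wording of each topic.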

## Important Notes

A summary; each rule is stated in the step it governs.

- **No question asks permission to gather, and nothing is saved without the advisor's agreement.** The questions before the document is written ask for facts only the advisor holds. The advisor is asked to agree to two things only: source 8's save (asked plainly, once per conversation, before the first save and in the same message as any data question still open) and a report run on a report-only portfolio system (source 2). Without agreement to the save, the document is written without the analytics (Data Gathering, source 8).
- **Outside content only from a connected, vetted provider**, never from a web search you chose to run, a fetched link or recall (a search the advisor asks for is theirs). With no provider connected, there is no outside source at all (Data Gathering, the first paragraph; Assemble, item 7).
- **Source 9 is the research platform** (for example Capital Group), read by the `research-read` subagent — up to three topics, the topic alone in each dispatch, its entries placed first in Talking Points as returned; no topic, or no connector, and the doc says nothing about it.
- **Report the writes in the close.** Anything created or renamed in a connected system is named in plain English at the end, as a report and not a second request (Output).
- **Claude never appears in the document in the first person** (Output).
- **Underperformance goes first, not buried** (Assemble, items 4 and 7).
- **Never a saved portfolio built on positions the advisor didn't supply** (Data Gathering, source 8).
- **Never fabricate performance numbers, plan probabilities, or client details.** If a source is unavailable and the advisor can't provide data, show the section as pending (Assemble the Prep Doc).
- **Flag compliance-sensitive content.** If the prep doc will be shared with the client, recommend running client-facing excerpts through **/compliance** (Output).
- **Watch for milestone triggers in the data** (Assemble, item 5).
- **Treat all client data as confidential**; only include what's needed for this meeting (Output).
