# [Client Household Name] — [Timeframe] Review Prep
**Meeting:** [date / time / location or Zoom] · **Prepared:** [date] · **Advisor:** [name]

---

## Executive Summary
[Two or three sentences for the advisor to read before walking in: where the household stands, the one or two things that will shape the conversation, and anything already awaiting a decision, such as an open client request or a commitment the advisor made. Describe each figure as within or outside the reference the Data Note names, never as good or bad; where there is no reference, write "no stated reference on file". Make no suitability call, and include nothing the sections below don't support.]

## Data Note
- **Sources and as-of:** [each system read, the as-of date it states, and any source link its read returned. When source 9 ran, list the research read's Sources lines under this one, one per piece, as returned, each with its link where it has one; when it didn't run, say nothing about source 9.] *(a "— pending" marker anywhere in this doc may name only a system this prep reads; with no custodian connected, it never names the custodian)*
- **Analytics subject:** [the saved portfolio the analytics ran on — name and date — or "built from today's holdings". Omit when no analytics ran.]
- **Figures computed on:** [$ total, and what it excludes: name each position proxied or left out at the advisor's direction, with its value. An account outside the confirmed set is not an exclusion, so never name it here. Omit when nothing was excluded.]
- **Reference:** [IPS dated [date] | assigned model [name], as of [date] | stated tolerance captured by [the meeting-intelligence tool] | no stated reference on file] — *every figure that carries a reference, the Executive Summary included, names it in exactly this form.*
- **Fee basis:** [include only when this doc uses a read that carries the analytics platform's own advisory-fee assumption; state that assumption and how it differs from the fee basis of the performance below. Omit otherwise.]
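
*(Authoring aid, left out of the finished prep: a minimal sketch of two Data Note rules, building the reference label once so every figure reuses the same wording, and allowing a pending marker only for a system this prep reads. The function names, parameters, `kind` values and sample inputs are hypothetical; only the output wording comes from this template.)*

```python
from typing import Optional, Set

DASH = "\u2014"  # the dash used in the template's pending marker


# Hypothetical helper: the kind values "ips", "model", "tolerance" are assumptions.
def reference_label(kind: Optional[str] = None, date: str = "",
                    name: str = "", tool: str = "") -> str:
    """Return the reference in one of the four forms the Data Note allows."""
    if kind == "ips":
        return f"IPS dated {date}"
    if kind == "model":
        return f"assigned model {name}, as of {date}"
    if kind == "tolerance":
        return f"stated tolerance captured by {tool}"
    return "no stated reference on file"


# Hypothetical helper: None means the marker must not be written.
def pending_marker(system: str, systems_read: Set[str]) -> Optional[str]:
    """Return a pending marker only for a system this prep reads."""
    if system not in systems_read:
        return None
    return f"{DASH} pending {system}"


# Illustrative inputs: no custodian is connected, so it gets no marker.
systems_read = {"CRM", "portfolio platform"}
label = reference_label("ips", date="2024-01-15")
print(label)                                      # IPS dated 2024-01-15
print(pending_marker("custodian", systems_read))  # None
```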

## 1. Client Snapshot
| | |
|---|---|
| Household | [names, ages] |
| Client since | [year] · Last review: [date] |
| Total AUM | $[X] across [N] accounts |
| Accounts | [each by masked number: registration type, title and date opened, per [source]] |
| Risk profile / IPS target | [e.g., Moderate Growth — 70/30] |

## 2. Relationship Signals
**Concerns:** [anything suggesting concern or dissatisfaction — or "none noted"] (source: [meeting date/ID from the meeting-intelligence tool, or CRM field])

**Life events / upcoming personal dates:** [birthdays, anniversaries, family milestones, health, job change, home purchase — or "none noted"] (source: [...])

**Proactive talking points (personal):** [e.g., "kid swimming for Stanford — ask about the meet"] (source: [...])

## 3. Since We Last Met
**Open action items from last meeting:**

| Action | Assignee | Status |
|---|---|---|
| [item] | [advisor / client] | [unknown — pending CRM, unless CRM confirms done] |

**Notable correspondence (last [timeframe-appropriate window]):**
- [date] — [summary; any open request]

**Open account alerts:** [alerts needing a reply or marked urgent, per [custodian], with masked account number] · *(no custodian connected → omit this line, never "pending")*

## 4. Portfolio Review
**Performance ([net of fees | gross of fees], as the platform reports it):**

| | QTD | YTD | 1-Yr | 3-Yr | Since Inception |
|---|---|---|---|---|---|
| Household | | | | | |
| Blended benchmark | | | | | |
| +/- | | | | | |
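
*(Authoring aid, left out of the finished prep: the +/- row is the difference of the two quoted returns, in percentage points, for each period $p$. The symbols and sample returns are hypothetical.)*

$$
\Delta_p = r_p^{\text{household}} - r_p^{\text{benchmark}},
\qquad \text{e.g. } 6.2\% - 7.0\% = -0.8 \text{ pp}
$$

*(A negative $\Delta_p$ means the household trailed the blended benchmark for that period.)*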

**Drivers:** Top contributors: [ ] · Top detractors: [ ]

**Holdings:** [positions by account, with market value and share of the account, per [source]]

**Allocation vs. target:**

| Asset Class | Target | Current | Drift | Note |
|---|---|---|---|---|
| | | | | |
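
*(Authoring aid, left out of the finished prep: a minimal sketch of filling the allocation table, where drift is current weight minus target weight in percentage points. The function name and weights are hypothetical.)*

```python
from typing import Dict, List


# Hypothetical helper. Drift = current - target, in percentage points.
def drift_rows(target: Dict[str, float], current: Dict[str, float]) -> List[str]:
    """Return one markdown table row per asset class, Note column left blank."""
    rows = []
    for name in target:
        t = target[name]
        c = current[name]
        rows.append(f"| {name} | {t:.1f}% | {c:.1f}% | {c - t:+.1f} pp | |")
    return rows


# Illustrative weights for a 70/30 target.
rows = drift_rows(
    {"Equity": 70.0, "Fixed income": 30.0, "Cash": 0.0},
    {"Equity": 74.5, "Fixed income": 23.5, "Cash": 2.0},
)
print("\n".join(rows))
```

*(With this sign convention, a positive drift is an overweight and a negative drift is an underweight.)*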

**Cash & flows:** [cash %, large deposits/withdrawals this period] · **Scheduled transfers:** [recurring and upcoming, per [custodian]] *(no custodian connected → omit "Scheduled transfers", never "pending")*

**Gains:** [unrealized gain/loss by account, and realized gain/loss for the period, per [source]]

**Alts held away:** *(one line; use the variant that matches the check's outcome)*
- *Positions found:* [N positions for [household], per [alts platform] · [the platform's own total, as of [date(s)], where it gave one] · upcoming capital calls: [each with amount and due date, as returned | not available from [alts platform], in its own words where it gave any] — not in AUM/drift above; see /alts-brief]
- *Nothing found:* [Nothing found in [alts platform] for [household] — searched [what the read reports it searched] | for a count of none: asked [what you asked the read for]]
- *Check failed:* [not checked — run /alts-brief if the household holds alts]

*(No alts platform read in this check → omit this line entirely. A platform whose holdings this doc already reads, Addepar as source 2 for example, is not an alts read, and its alternative positions stay in Holdings. Never write "pending" or a sentence saying no platform is connected.)*
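
*(Authoring aid, left out of the finished prep: a minimal sketch of choosing the "Alts held away" variant. The function, its parameters, the return labels and the platform name "ExampleAlts" are hypothetical.)*

```python
from typing import Optional, Set


# Hypothetical helper: returns which variant to write, or "omit".
def alts_variant(platform: Optional[str], holdings_sources: Set[str],
                 failed: bool = False, positions: int = 0) -> str:
    # No alts platform, or one already read for Holdings: drop the line.
    if platform is None or platform in holdings_sources:
        return "omit"
    # A failed check has its own variant in the template.
    if failed:
        return "check failed"
    return "positions found" if positions > 0 else "nothing found"


holdings_sources = {"Addepar"}
print(alts_variant("Addepar", holdings_sources, positions=3))      # omit
print(alts_variant("ExampleAlts", holdings_sources, positions=3))  # positions found
```

*(Testing for failure before the count keeps a failed check from being written up as "nothing found".)*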

**Current positioning:** *(omit this line when no analytics ran, whether the platform isn't connected or the advisor declined the save; never write "pending" or a line saying it wasn't run)* [a short summary, not a table: geography read within the sleeves, and sector or sub-asset class within each sleeve. It bridges the allocation data above and the analytics below.]

**Portfolio analytics:** *(each line omitted independently when that read is unavailable; omit the block when no analytics ran — never "pending")*
- *Volatility & risk drivers:* [what the read returned] — [within/outside] the [reference, exactly as the Data Note names it]
- *Stress test impact:* [worst first, ranked against the benchmark where one was named — hypothetical shocks on current holdings, not a forecast] — [within/outside] the [reference]
- *Allocation vs. closest model:* [the platform's nearest match: name, equity split, risk profile, link. This is the platform's match, not a judgment that the household's split is right.]

**Further reads:** *(added by revision only if the advisor asked for them; omit entirely otherwise)*
- *Thematic / factor exposure:* [what the read returned]
- *Concentration & flagged issues:* [what the read returned]
- *Peer / model comparison:* [what it compared against, and over what window]
- *Wealth projection:* [the platform's percentile bands, nominal and real, over its horizon — a hypothetical range simulated from forward assumptions, not a forecast or a plan result]

## 5. Planning Opportunities
- [ ] Rebalance: [drift against the reference, per the portfolio platform — for discussion]
- [ ] Tax-loss harvesting: [positions with unrealized losses the portfolio platform or custodian returned — for discussion]
- [ ] Roth conversion: [what the data shows, e.g., an income change noted in the CRM; worth modeling]
- [ ] RMD / QCD planning: [if applicable]
- [ ] 529 funding: [status / opportunity]
- [ ] Beneficiary & estate doc review: [documents uploaded in this period, tax returns included, per the estate platform]
- [ ] Insurance / liability gaps: [notes]

**Plan snapshot** ([planning platform], plan last updated [date]): Net worth $[total] — $[assets] assets, $[liabilities] liabilities · Probability of success [X.X]% · Goals: [name — $[initial expense], starting [year]]

*(Report figures exactly as the planning platform returned them, never recomputed. No plan on file → net worth is the only figure; probability of success and goals read "not applicable — no plan on file", never 0% and never left out.)*
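
*(Authoring aid, left out of the finished prep: a minimal sketch of the no-plan rule. The function, the dictionary keys and the sample plan are hypothetical, and it assumes values arrive as display strings so they pass through without recomputation.)*

```python
from typing import Optional, Tuple

DASH = "\u2014"  # the dash used in the template's wording
NO_PLAN = f"not applicable {DASH} no plan on file"


# Hypothetical helper: the keys "probability", "goals", "name", "expense"
# and "start" are assumptions, not a planning platform's schema.
def plan_fields(plan: Optional[dict]) -> Tuple[str, str]:
    """Return (probability of success, goals) as display text."""
    # Only a missing plan triggers the fallback wording.
    if plan is None:
        return NO_PLAN, NO_PLAN
    goals = "; ".join(
        f"{g['name']} {DASH} ${g['expense']}, starting {g['start']}"
        for g in plan["goals"]
    )
    return f"{plan['probability']}%", goals


# Illustrative plan with values kept as the strings that were returned.
sample = {
    "probability": "87.5",
    "goals": [{"name": "College", "expense": "40,000", "start": "2030"}],
}
print(plan_fields(sample))
print(plan_fields(None))
```

*(Checking `plan is None` keeps "no plan" separate from a plan whose returned probability really is 0.0%.)*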

**Tax snapshot** ([estate platform], tax year [YYYY]): Filing status [ ] · AGI $[X] · Taxable income $[X] · Federal tax $[X] · State tax $[X] · Capital gains $[X] · Dividends $[X] · Deductions $[X] · Brackets: [federal and state, as the platform returned them]

## 6. Proposed Agenda ([30–45] min)
1. Welcome & life updates — 5 min
2. Markets in plain English — 5 min
3. Your portfolio: performance & positioning — 10 min
4. Planning opportunities — 10 min
5. Open discussion items — 5 min
6. Action items & next meeting — 5 min

## 7. Talking Points & Anticipated Questions
**Underperformance** *(only when the portfolio trailed its benchmark — item 4; omit otherwise)*: [honest explanation]

**Research platform — [provider] — For discussion** *(source 9; one entry per topic searched; comes first in this section, after only the underperformance point. When this source was not read, omit the whole block and write nothing about research anywhere in the doc: an advisor-named topic becomes a talking point below, drawn from the household's own sources, with no line saying research is missing.)*

[The research reads' entries (source 9), exactly as returned, in the order the topics were searched.]

*(the read's Sources lines go under the Data Note's Sources and as-of line, not here)*

**Talking points:**
1. [plain-English point]

*(Personal/relationship talking points live in Relationship Signals above — don't repeat them here.)*

**Firm insights / trends (if available):** [firm-wide trending topics, sentiment, referral opportunities — separate from this household's own "what changed"]

**Likely questions & framing:**
- *"[Anticipated question]"* → [suggested honest framing]

*† flagged by [platform] for discussion; not a recommendation* *(only when a line in this section is marked †)*

## 8. Action Items (draft — confirm in meeting)
*(when source 9 was not read, include no item to find, source, or add research)*

| # | Action | Owner | Due |
|---|---|---|---|
| 1 | | | |

---
*Prepared with Claude for Financial Advisors. For internal use; run client-facing excerpts through /compliance before sharing.*
